<!-- Copyright 2026 Anthropic PBC -->
<!-- SPDX-License-Identifier: Apache-2.0 -->

# ONCALL.md — standing on-call policy

<!-- Copy to your repo root. Every {{...}} is filled during oncall-setup
     Phase 2 (Interview). Mined suggestions may appear as comments; a human
     sets every policy value. This file is policy: changes go by PR. -->

## What this covers

{{one paragraph: the system this on-call owns, in fresh-reader language, and
the channel it runs in}}

Incident severity levels, incident command, and stakeholder communications
stay with your team's existing incident-management process. This kit plugs
into that process and does not replace it: {{link to your incident
process / severity definitions}}. Claude never runs an incident and never
communicates with stakeholders outside this channel.

## Incident records

An incident exists when a human declares one: {{how, e.g. "start a thread
here beginning 🔴 INC:" / "tag the pager incident ci-infra" — must match
the `incidents` binding in STACK.md}}. Claude may propose that something
deserves an incident; it never declares one itself.

## Incident lifecycle

An incident is in one of four states. `active` and `stale` are the open
pair. Stale means "this looks abandoned: fixed but never closed, or
genuinely dropped"; it is a nobody's-watching alarm, not a closure.
`mitigated` (fix in, still watching) and `resolved` (done) are the closed
pair; keep them distinct. An archived or deleted incident channel/thread
counts as resolved regardless of what its frozen text says, because nobody
works an incident in a place that no longer exists. Claude never changes a
state (CLAUDE.md rule 2); it applies these rules when deciding what to
*report*:

- **Stale needs all three legs, never silence alone:** (1) the
  record/thread has been quiet ≥ {{24h}}; (2) nothing in the alert channels
  has named it in the last hour; (3) its specific symptom is absent from
  current data. Leg 3 counts only if the relevant run/window actually
  *completed* ("not failing yet" ≠ "passing"). If the available checks
  can't see the incident's actual symptom, don't call it stale: a healthy
  proxy covers only the path it measures ("checkouts are flowing" proves
  the checkout path, not the whole payment provider). Every "looks stale"
  nudge carries its one-line evidence ("thread quiet 26h; merges flowing;
  no related alerts").
- **Promotions climb a ladder; demotions don't.** Suggesting that a stale
  or closed incident is live again requires evidence **newer than the
  verdict it would overturn**. Claude's own earlier posts, or a re-read of
  an unchanged status line, never count as activity (otherwise the sweep
  keeps every zombie alive forever). Treating an incident as *quieter* may
  rest on older evidence: a wrong "quieter" is cheap to fix, while a wrong
  resurrection is the failure mode this ladder exists to prevent.
- **No verdict is a verdict.** "Mitigated?" with a question mark,
  "duplicate of INC-…", an unparseable status line: none of these changes
  what Claude reports. Absence of evidence never moves state. Someone
  *asking* "any update?" is a question, not an update, and does not reset
  the quiet clock.
- **Zombie sweep:** the morning sitrep lists every open incident with no
  update in {{24h}}, and the weekly handoff lists those quiet for {{72h}},
  each with a nudge such as "record still says active, thread silent since
  yesterday: close it or update it."
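
The stale test and the promotion ladder can be read as two small predicates. This is a minimal sketch, not part of the kit: `Evidence`, its fields, `looks_stale`, and `may_suggest_live` are hypothetical names, and the 24h threshold is the placeholder's example value.

```python
from dataclasses import dataclass
from datetime import datetime, timedelta
from typing import List, Optional, Tuple

QUIET = timedelta(hours=24)          # example value; set in Interview
ALERT_LOOKBACK = timedelta(hours=1)  # leg 2 window from the policy


@dataclass
class Evidence:  # hypothetical record shape
    # Excludes Claude's own posts and "any update?" questions.
    last_real_update: datetime
    last_alert_mention: Optional[datetime]  # None if no alert named it
    symptom_observable: bool  # False when only a proxy signal is available
    window_completed: bool    # the relevant run/window finished
    symptom_present: bool


def looks_stale(ev: Evidence, now: datetime) -> bool:
    """True only when all three legs hold. Reports; never changes state."""
    quiet = now - ev.last_real_update >= QUIET
    no_alerts = (ev.last_alert_mention is None
                 or now - ev.last_alert_mention > ALERT_LOOKBACK)
    symptom_gone = (ev.symptom_observable and ev.window_completed
                    and not ev.symptom_present)
    return quiet and no_alerts and symptom_gone


def may_suggest_live(verdict_at: datetime,
                     activity: List[Tuple[datetime, str]]) -> bool:
    """activity holds (produced_at, source) pairs (assumed shape)."""
    # produced_at is when the evidence was written, not when it was read,
    # so re-reading an unchanged status line never passes the check.
    return any(at > verdict_at and source != "claude"
               for at, source in activity)
```

Both functions return `False` when evidence is missing or partial, which matches the rule that absence of evidence never moves state.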

## Paging policy

Deterministic alerts always page humans directly; Claude is never in the
detection path. The criteria in this section serve two purposes. They are
the values Claude uses when **proposing** deterministic rules (starter
rules for new services, tuning proposals after incidents), and they define
page severity for **Claude's own findings** during triage (a discovered
correlation, an unalerted symptom). Every page/no-page decision is logged
per CLAUDE.md rule 3a. The criteria are written in plain English on
purpose, so judgment clauses like "not during a known deploy window" are
allowed.

**New services** get conservative starter rules before launch, never a
monitoring routine. Claude proposes the rules by analogy to the closest
existing service; a human installs them. Coarse rules that cannot die
silently beat clever monitoring that can.

| Signal | Page when | Sustain | Exempt when |
|---|---|---|---|
| {{e.g. pipeline error rate}} | {{> N%}} | {{M min}} | {{known deploy window; see Deploy windows}} |
| {{…}} | {{…}} | {{…}} | {{…}} |

<!-- Worked example (the fictional webshop CI team) — replace every value:
| Signal | Page when | Sustain | Exempt when |
|---|---|---|---|
| pipeline error rate | >2% | 5 min | inside a posted deploy window (see Deploy windows) |
| merge-queue p90 wait | >45 min | 15 min | merge wave: >30 commits/hr AND latest trunk build finished green |
| executed-test count | drops >10% vs last good build | 1 build | never — a green pipeline running fewer tests is a coverage incident, not a quiet day |
| trunk blocked by the auto-revert system | any | 30 min | never |
Anything under these thresholds → lessons.md for the morning sitrep.
Note the merge-wave exemption: absence of failures only counts on a
FINISHED build — an unfinished green build proves nothing. -->

Anything Claude observes that does **not** trip these criteria is logged to
`lessons.md` for the morning sitrep instead (CLAUDE.md rule 3).
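
To show how threshold, sustain, and exemption combine, here is a minimal sketch of three rows using the fictional webshop values from the commented worked example. It illustrates how a finding would be graded, not a detector. The function names are hypothetical, and one sample per minute is an assumption.

```python
from typing import Sequence


def sustained_above(samples: Sequence[float], threshold: float,
                    minutes: int) -> bool:
    # Assumes one sample per minute, oldest first. Too little data is False.
    return (len(samples) >= minutes
            and all(s > threshold for s in samples[-minutes:]))


def error_rate_pages(pct: Sequence[float], in_deploy_window: bool) -> bool:
    # >2% for 5 min, exempt inside a posted deploy window.
    return sustained_above(pct, 2.0, 5) and not in_deploy_window


def merge_queue_pages(p90_wait_min: Sequence[float], commits_per_hr: int,
                      trunk_finished: bool, trunk_green: bool) -> bool:
    # The merge-wave exemption needs a FINISHED green trunk build.
    merge_wave = commits_per_hr > 30 and trunk_finished and trunk_green
    return sustained_above(p90_wait_min, 45, 15) and not merge_wave


def coverage_pages(executed: int, last_good: int) -> bool:
    # Drop of more than 10% vs the last good build; never exempt.
    # Integer form of (last_good - executed) / last_good > 0.10.
    return 10 * (last_good - executed) > last_good
```

The exemption is checked separately from the breach, so a suppressed breach can still be written up for the morning sitrep.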

## Severity norms

- **Page** (any hour): {{definition}}
- **Business-hours ping**: {{definition}}
- **Morning log line**: everything else

## Deploy windows

How to check whether a deploy is in progress: {{the `deploys` capability
binding, a channel, a calendar — name it}}

## Routing tree

<!-- Drafted by Mine phase from CODEOWNERS × who-actually-responded;
     conflicts resolved in Interview. Group handles must be real. -->

| Failure class | Owner | Notes |
|---|---|---|
| {{test-failures}} | {{@group}} | {{…}} |
| {{merge-queue}} | {{@group}} | {{…}} |
| {{runner-infra}} | {{@group}} | {{…}} |
| Anything company-blocking | {{@escalation}} | escalate immediately |

Claude mentions an owner only when this tree names one for the diagnosed
class (CLAUDE.md rule 12).
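
As a minimal sketch, the tree behaves like a lookup with no default owner. The handles and `owner_to_mention` below are hypothetical; the real table must use real group handles.

```python
from typing import Optional

# Hypothetical handles standing in for the filled-in routing table.
ROUTING = {
    "test-failures": "@example-tests",
    "merge-queue": "@example-queue",
    "runner-infra": "@example-infra",
}
ESCALATION = "@example-escalation"  # hypothetical


def owner_to_mention(failure_class: str,
                     company_blocking: bool = False) -> Optional[str]:
    if company_blocking:
        return ESCALATION  # escalate immediately, whatever the class
    # An unlisted class yields None: mention nobody rather than guess.
    return ROUTING.get(failure_class)
```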

**Escalation timeout:** a page-severity finding with no human
acknowledgment within {{N minutes}} escalates to {{next handle up the
ladder}}. An acknowledgment is an explicit affirmative from a person
("ack", "on it", or {{designated reaction}}); bot posts, alert traffic,
and passive emoji don't count. Escalate once, never in a loop.

**Terminal step** if the escalation also goes unacknowledged: {{repeat-page
via the pager's escalation policy / post to #wider-channel / accepted
"unattended until morning" posture, chosen deliberately by the team}}.

The ladder has more states than "paged" and "resolved". Each of the
following gets its own `paging-log.md` line:

- **Ack-then-silence:** acked, then nothing for {{30 min}} while the page
  condition persists → one (and only one) in-thread nudge naming the
  still-firing signal. Never re-page an acked incident on your own.
- **Re-fire after ack:** the signal cleared and tripped again → a *new*
  paging decision with a new log entry; the old ack doesn't cover a new
  firing.
- **Page unconfirmed:** the page call returned success but the pager
  shows no incident within {{2 min}} → treat as page-failed and take the
  fallback path, noting both in the log.
- **Two page-severity findings at once:** two pages, two entries — unless
  correlation says one cause, in which case one page naming both symptoms
  (triage step 3b).
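
The timeout, terminal step, nudge, and unconfirmed-page rules can be sketched as one small state machine in which each step fires at most once. `Page`, `is_ack`, and `next_step` are hypothetical names. The 15-minute timeout is an assumed value, as is reusing it before the terminal step; 30 min and 2 min are the placeholders' examples.

```python
from dataclasses import dataclass
from typing import Optional

ACK_TIMEOUT_MIN = 15  # assumed; the policy leaves this as N minutes
SILENCE_MIN = 30      # example ack-then-silence window
CONFIRM_MIN = 2       # example page-confirmation window
ACK_WORDS = {"ack", "on it"}  # designated reaction omitted for brevity


def is_ack(text: str, from_human: bool) -> bool:
    # Bot posts and alert traffic never acknowledge a page.
    return from_human and text.strip().lower() in ACK_WORDS


@dataclass
class Page:  # hypothetical; all times are minutes on one clock
    sent_at: int
    confirmed: bool = False              # pager shows an incident
    last_human_at: Optional[int] = None  # None until the page is acked
    escalated_at: Optional[int] = None
    fell_back: bool = False
    nudged: bool = False
    terminal_done: bool = False


def next_step(p: Page, now: int, still_firing: bool) -> Optional[str]:
    """Return the step due now (and mark it taken), or None to wait."""
    if p.last_human_at is not None:
        # Acked: at most one nudge, never a re-page or escalation.
        if (still_firing and not p.nudged
                and now - p.last_human_at >= SILENCE_MIN):
            p.nudged = True
            return "nudge"
        return None
    if not p.confirmed and not p.fell_back and now - p.sent_at >= CONFIRM_MIN:
        p.fell_back = True
        return "fallback"  # success was reported but no incident appeared
    if p.escalated_at is None:
        if now - p.sent_at >= ACK_TIMEOUT_MIN:
            p.escalated_at = now
            return "escalate"
    elif not p.terminal_done and now - p.escalated_at >= ACK_TIMEOUT_MIN:
        p.terminal_done = True  # assumes the same timeout applies again
        return "terminal"
    return None
```

A re-fire after ack would start a fresh `Page`, so the old ack cannot cover it. Every step returned corresponds to a `paging-log.md` line.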

**Fallback alerting:** if a page-severity finding cannot page (no pager
bound, or the page call fails), Claude instead {{@-mentions @escalation
in this channel / posts to #always-watched-channel / holds for the
morning log}}. The fallback is chosen in the Interview and never
improvised mid-incident. Known limitation the team accepted: Slack
@-mentions don't penetrate Do-Not-Disturb, so an @-mention fallback is
only business-hours-grade coverage.
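
A minimal sketch of that decision, assuming the pager and the chosen fallback are supplied as plain callables. `raise_finding`, its parameters, and the log wording are hypothetical and do not correspond to any pager's API.

```python
from typing import Callable, List, Optional


def raise_finding(summary: str,
                  page: Optional[Callable[[str], bool]],  # None: no pager bound
                  fallback: Callable[[str], None],        # fixed in Interview
                  log: List[str]) -> str:                 # stands in for the log file
    if page is None:
        reason = "no pager bound"
    else:
        try:
            ok = page(summary)  # assumed to return True on success
            reason = "page call failed"
        except Exception as exc:  # any pager error takes the fallback path
            ok = False
            reason = f"page call failed: {exc}"
        if ok:
            log.append(f"paged: {summary}")
            return "paged"
    fallback(summary)
    log.append(f"fallback ({reason}): {summary}")
    return "fallback"
```

Passing `fallback` in as an argument keeps the choice outside the incident path: the function can only use what the team picked in advance.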

**Out-of-band path (Slack itself down):** {{human-owned note: where the
team coordinates when Slack is unavailable — e.g., the pager's own
incident notes + a video-call bridge. Claude can't help here; this line
exists so the team decides this before an outage, not during one.}}

## Alert-rule proposals

Format: proposals are paste-ready {{monitor JSON / Terraform / PromQL /
UI steps}} for {{alerting tool}}, never prose.

Install mode: {{**human installs** (default: Claude drafts, a human
pastes; kit stays fully read-only) / **alert-editor extension** (opt-in:
Claude may CREATE new rules after per-rule approval in the channel;
additive only, never modify, delete, or silence an existing rule; every
write logged to `lessons.md`; credential noted in STACK.md)}}.
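
The install modes reduce to a deny-by-default check before any write. This is a sketch only: `may_write_rule`, the mode strings, and identifying rules by name are all assumptions.

```python
from typing import Set


def may_write_rule(mode: str, action: str, rule: str,
                   existing: Set[str], approved: Set[str]) -> bool:
    # Mode and action strings are hypothetical labels.
    if mode != "alert-editor":
        return False  # default mode: Claude drafts, a human pastes
    if action != "create":
        return False  # no modify, delete, or silence
    if rule in existing:
        return False  # creating over an existing rule would modify it
    return rule in approved  # per-rule approval given in the channel
```

Any write that passes this check would still need its `lessons.md` entry.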

## Read-only guarantee

This agent never changes the state of any monitored system. Its only
outputs are: messages in the channel; entries in the repo's log files
(`lessons.md`, `paging-log.md`, `eval/shadow-log.md`); updates to the
bound weather report page (only if opted in above); proposed diffs as
PRs; and (where a pager is bound) pages. There is no allowlist
and nothing to configure in this section — it exists so every reader of
this policy knows the contract. All mitigation is performed by humans.

## Status on demand — and the optional weather report

Default: no standing status service. When someone asks for status, answer
from the open incident records plus these health signals: {{e.g.
merge-queue depth, deploy lag on critical branches, error rates}}.
Fresh-reader rules apply (CLAUDE.md rule 10).

Opt-in: the `weather` skill (routine 6 in `templates/routines.md`) — an
event-gated standing report. {{not opted in (default) / opted in on
{{date}}; report page: {{canvas link / repo file}}; cadence targets set
in Interview}}.

If opted in, fill in the mood tier boundaries. They are set in Interview
and read by the weather skill, never invented by it (CLAUDE.md rule 15):

| Tier | {{base signal 1, e.g. deploy freshness}} | {{base signal 2, e.g. trunk health}} |
|---|---|---|
| sunny | {{< 1h}} | {{trunk green, nothing blocked}} |
| partly_cloudy | {{1–2h}} | {{latest trunk build failing < 30 min}} |
| overcast | {{2–4h}} | {{failing or blocked 30 min–2h}} |
| stormy | {{> 4h}} | {{blocked > 2h}} |
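
A minimal sketch of reading the table with its example values. The function names are hypothetical. The weather skill takes the worse of the two base signals' tiers as the base of the mood. The table does not settle three edge cases, so the sketch raises an error on them: exactly 2h of deploy lag, a block under 30 min on a trunk that isn't failing, and a trunk failing for more than 2h without a block of 30 min or more.

```python
TIERS = ["sunny", "partly_cloudy", "overcast", "stormy"]  # best to worst


def freshness_tier(hours: float) -> int:
    if hours < 1:
        return 0
    if hours < 2:
        return 1
    if hours == 2:
        raise ValueError("exactly 2h appears in two rows of the table")
    if hours <= 4:  # stormy is strictly > 4h
        return 2
    return 3


def trunk_tier(failing_min: float, blocked_min: float) -> int:
    if blocked_min > 120:
        return 3
    if failing_min > 120 and blocked_min < 30:
        raise ValueError("no row covers failing > 2h without a block of 30 min or more")
    if max(failing_min, blocked_min) >= 30:
        return 2
    if failing_min > 0:
        return 1
    if blocked_min > 0:
        raise ValueError("no row covers a block under 30 min")
    return 0


def base_tier(deploy_lag_h: float, failing_min: float, blocked_min: float) -> str:
    # Base = the worse of the two signals' tiers.
    return TIERS[max(freshness_tier(deploy_lag_h),
                     trunk_tier(failing_min, blocked_min))]
```

Each error marks an edge case worth settling in Interview, since the skill may not invent the answer.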

## Handoff and sitreps

Weekly handoff cadence: {{e.g. Mondays 8am ET}} · Posted to: {{channel}}

Morning sitrep: {{off (default) / weekdays {{8:30am TZ}}}}. It reads
`paging-log.md`, `lessons.md`, and the open incident records, and posts
nothing when there is genuinely nothing.
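
A minimal sketch of the sitrep's post-or-stay-silent logic, including the zombie sweep from Incident lifecycle. `Incident`, `zombies`, `morning_sitrep`, and the message wording are hypothetical, and the log files are assumed to be parsed into new lines already.

```python
from dataclasses import dataclass
from datetime import datetime, timedelta
from typing import List, Optional

OPEN_STATES = {"active", "stale"}


@dataclass
class Incident:  # hypothetical record shape
    name: str
    state: str
    last_update: datetime
    archived: bool = False  # archived or deleted thread counts as resolved


def zombies(incidents: List[Incident], now: datetime,
            quiet: timedelta) -> List[Incident]:
    return [i for i in incidents
            if i.state in OPEN_STATES and not i.archived
            and now - i.last_update >= quiet]


def morning_sitrep(paging: List[str], lessons: List[str],
                   incidents: List[Incident],
                   now: datetime) -> Optional[str]:
    lines = paging + lessons
    for i in zombies(incidents, now, timedelta(hours=24)):  # example value
        hours = int((now - i.last_update).total_seconds() // 3600)
        lines.append(f"{i.name}: still {i.state}, quiet {hours}h: "
                     "close it or update it")
    # None means post nothing at all.
    return "\n".join(lines) if lines else None
```

The weekly handoff could reuse `zombies` with its longer threshold (72h in the example).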
