<!-- Copyright 2026 Anthropic PBC -->
<!-- SPDX-License-Identifier: Apache-2.0 -->

# STACK.md — capability → connection map

<!-- Generated by oncall-setup Phase 0 (Discover). This is the ONLY file in
     the kit that names vendors. Skills refer to capabilities; this file
     binds them. Regenerate when connections change. -->

Generated: {{date}} · Channel: {{#channel}} · Probed by: oncall-setup

| Capability | Bound to | Probe result | Notes |
|---|---|---|---|
| `metrics` | {{e.g. the Datadog connection}} | {{✅ listed dashboards; read ci.* metrics}} | {{key dashboards by name}} |
| `logs` | {{e.g. the Splunk connection}} | {{✅ ran a test query}} | {{index names}} |
| `pager` | {{e.g. the PagerDuty connection}} | {{✅ read last 5 incidents; NOT tested: creating pages}} | {{service + escalation policy names}} |
| `code` | {{e.g. the GitHub connection}} | {{✅ read CODEOWNERS, recent PRs}} | {{repos in scope}} |
| `alert-channels` | {{#channels, listed}} | {{✅ member of all}} | {{which are automated-only vs. chatter}} |
| `incidents` | {{where incident records live: threads in the on-call channel (default) / per-incident channels / pager incidents / tickets}} | {{✅ can read + post to records}} | {{how a human opens one, e.g. "🔴 INC:" thread}} |
| `deploys` | {{feed/channel, or "via code"}} | {{…}} | {{…}} |
| `flags` | {{e.g. the feature-flag tool}} | {{✅ read flag states + change history; NOT tested: writes (none permitted)}} | {{flag changes are timeline events for triage; ramp-downs are proposed as plans and executed by humans}} |
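
Because skills name capabilities and this table binds them, resolving a capability amounts to a table lookup. A minimal sketch of that lookup, assuming the table keeps the column order above and no cell contains a literal `|`. The `parse_bindings` helper and the sample rows are hypothetical, not part of the kit.

```python
import re

# Assumption: a binding row starts with a backticked capability name,
# and its second cell is the "Bound to" value.
ROW = re.compile(r"^\|\s*`([a-z-]+)`\s*\|([^|]*)\|")


def parse_bindings(markdown: str) -> dict[str, str]:
    """Hypothetical helper: map each capability to its "Bound to" cell."""
    bindings = {}
    for line in markdown.splitlines():
        match = ROW.match(line)  # header and separator rows do not match
        if match:
            bindings[match.group(1)] = match.group(2).strip()
    return bindings


# Hypothetical filled-in table, for illustration only.
SAMPLE = """\
| Capability | Bound to | Probe result | Notes |
|---|---|---|---|
| `metrics` | the Datadog connection | listed dashboards | |
| `pager` | the PagerDuty connection | read last 5 incidents | |
"""

print(parse_bindings(SAMPLE)["pager"])  # → the PagerDuty connection
```

The caller asks for `pager` and never names the vendor, so swapping vendors changes only this table.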

## Gaps

<!-- List every unbound capability and what degrades without it. Example: -->
- {{e.g. no `pager` connected → paging routine skipped; page-severity
  incidents fall back to @-mentioning {{@escalation}} per ONCALL.md}}
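
Gap detection and the `pager` fallback can be sketched as follows, assuming a capability counts as unbound when it is missing, empty, or still an unfilled placeholder. The function names, the returned strings, and the `@oncall-lead` handle are hypothetical.

```python
CAPABILITIES = ("metrics", "logs", "pager", "code",
                "alert-channels", "incidents", "deploys", "flags")


def find_gaps(bindings: dict[str, str]) -> list[str]:
    """Hypothetical helper: list capabilities with no usable binding."""
    gaps = []
    for name in CAPABILITIES:
        value = bindings.get(name, "").strip()
        # Assumption: a value still in double braces was never filled in.
        if not value or value.startswith("{{"):
            gaps.append(name)
    return gaps


def page_severity_route(bindings: dict[str, str], escalation: str) -> str:
    """Hypothetical helper: page if `pager` is bound, else @-mention."""
    if "pager" in find_gaps(bindings):
        return f"mention {escalation}"
    return f"page via {bindings['pager'].strip()}"


# Hypothetical bindings with no pager connected.
no_pager = {"metrics": "the Datadog connection", "pager": ""}
print(page_severity_route(no_pager, "@oncall-lead"))  # → mention @oncall-lead
```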

## Access posture

All bindings are read-only. The kit does not support write credentials to
monitored systems; the only outbound action a binding may carry is sending
a page via the `pager` capability. The `flags` binding is read-only like
all others: ramp proposals are plans that a human executes. There is one
permitted exception: if `ONCALL.md` records the opt-in alert-editor
extension, the `metrics`/alerting binding may carry an **additive-only**
rule-creation credential
({{not opted in / opted in on {{date}}, credential: {{name}}}}).
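
A minimal sketch of these rules, assuming hypothetical action names (`read`, `send_page`, `create_rule`) and a hypothetical `is_permitted` check. It covers monitored systems only and leaves out posting to `incidents` records.

```python
def is_permitted(capability: str, action: str,
                 alert_editor_opted_in: bool = False,
                 rule_approved: bool = False) -> bool:
    """Hypothetical check; action names are assumptions, not kit identifiers."""
    if action == "read":
        return True  # every binding may read
    if capability == "pager" and action == "send_page":
        return True  # the one outbound action
    if capability == "metrics" and action == "create_rule":
        # Additive-only, only when ONCALL.md records the opt-in,
        # and only after per-rule approval in the channel.
        return alert_editor_opted_in and rule_approved
    return False  # deny everything else, including flag writes and rule edits


print(is_permitted("flags", "ramp_down"))                  # → False
print(is_permitted("metrics", "create_rule", True, True))  # → True
print(is_permitted("metrics", "delete_rule", True, True))  # → False
```

Denying by default keeps the opt-in additive: it unlocks rule creation only, so editing or deleting an existing rule stays blocked.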
