<!-- Copyright 2026 Anthropic PBC -->
<!-- SPDX-License-Identifier: Apache-2.0 -->

# lessons.md — the living incident log

<!-- Seeded by oncall-setup Phase 1 from your incident history; Claude
     appends to it after every incident without asking (CLAUDE.md rule 8);
     humans prune it at any time. Newest first, below the status banner. -->

Status: {{one line, kept current — e.g. "quiet week; watching the
runner-image pin from INC-example; next: promote #merge-queue (3
recurrences)"}}

<!-- The banner is the resume point: anyone (or any session) picking this
     file up reads the first five lines and knows where things stand.
     Claude updates it whenever it appends an entry. -->

## Entry formats — three kinds

**Incident entry** (the default: a resolved incident or a disproven hypothesis):

```
## {{date}} · {{one-line title}} · #{{failure-class-tag}} · {{INC-nnn or thread link}}
- What happened: {{one fresh-reader sentence}}
- Root cause: {{mechanism, with evidence link}}
- Fix: {{what resolved it, who decided}}
- Gotcha / rule: {{the reusable lesson — the reason this file exists}}
```

**Investigation entry** (a long or inconclusive investigation whose trail is
worth keeping, so no future session re-walks the same dead ends):

```
## {{date}} · Investigation: {{what}} · #{{tag}} · {{thread link}}
| step | result |
|---|---|
| {{check run}} | {{✅/❌ + link}} |
- Checked out on paper: {{everything that SHOULD make it work, each
  verified ✅; complete this list before declaring a mystery}}
- Could not verify: {{what, why, and the exact one-line command the owner
  should run; hand the human a grep, not a mystery}}
- Rabbit holes eliminated: {{hypothesis → the evidence that killed it}}
- Confidence: {{~N%, plus the named alternative that covers the remaining %}}
```

**GOTCHA one-liner** (a tool or environment surprise, not an incident):

```
- GOTCHA ({{date}}): {{the surprise, and the rule it implies — one line}}
```
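
Each of the three formats can be recognized from its first line alone. A
minimal sketch of that, assuming ISO dates and the literal ` · ` separator
used in the templates; `classify` and the regex names are hypothetical, not
part of oncall-setup:

```python
import re

# Assumption: ISO dates and " · " separators, as in the example entries.
DATE = r"(?P<date>\d{4}-\d{2}-\d{2})"
HEADING = re.compile(
    rf"^## {DATE} · (?P<title>.+) · #(?P<tag>[\w-]+) · (?P<ref>.+)$"
)
GOTCHA = re.compile(rf"^- GOTCHA \({DATE}[^)]*\): (?P<text>.+)$")


def classify(line):
    """Hypothetical helper: return (kind, fields), or None for other lines."""
    match = HEADING.match(line)
    if match:
        fields = match.groupdict()
        # Incidents and investigations share a heading shape; only the
        # "Investigation:" marker in the title tells them apart.
        if "investigation:" in fields["title"].lower():
            return "investigation", fields
        return "incident", fields
    match = GOTCHA.match(line)
    if match:
        return "gotcha", match.groupdict()
    return None
```

Unfilled template lines return `None`, because `{{date}}` is not a date.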

## Graduation

When a tag accumulates **3 entries with the same mechanism**, or an entry
stops being a story and becomes a *procedure* (a checklist someone could
follow cold), promote it into that class's reference file by PR
(CLAUDE.md rule 9) and replace the promoted entries with one pointer line.
Record the promotion itself as an entry, so the reference file's provenance
can point back here.
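
The counting half of this rule is mechanical. A minimal sketch that lists
tags at or over the threshold, assuming ISO-dated headings in the entry
format above; `graduation_candidates` and the sample headings are
hypothetical:

```python
import re
from collections import defaultdict

# Assumption: headings use ISO dates and " · " separators.
HEADING = re.compile(
    r"^## \d{4}-\d{2}-\d{2} · (?P<title>.+) · #(?P<tag>[\w-]+) · "
)


def graduation_candidates(text, threshold=3):
    """Hypothetical helper: map each tag with >= threshold entries to its titles."""
    titles = defaultdict(list)
    for line in text.splitlines():
        match = HEADING.match(line)
        if match:
            titles[match["tag"]].append(match["title"])
    return {tag: found for tag, found in titles.items() if len(found) >= threshold}


# Hypothetical log: three entries share one tag, one entry has another.
sample = "\n".join([
    "## 2026-01-03 · stall c · #merge-queue · thread-link",
    "## 2026-01-02 · stall b · #merge-queue · thread-link",
    "## 2026-01-01 · stall a · #merge-queue · thread-link",
    "## 2025-12-30 · one-off · #process · thread-link",
])
print(graduation_candidates(sample))
# {'merge-queue': ['stall c', 'stall b', 'stall a']}
```

The result is only a shortlist: a shared tag does not prove a shared
mechanism, so the root-cause lines still need reading before the PR.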

---

## 2026-06-30 · Example: retired skip rules resurrected by read-mode flag · #test-failures · INC-example
- What happened: tests that should have run were silently skipped after a
  loader's read-mode flag flipped; the executed-test count dropped while
  the pipeline stayed green.
- Root cause: dual-read mode surfaced 44 stale rules from a secondary
  store (evidence: executed-set diff, flag-change timestamp).
- Fix: reverted the read-mode flag; executed-count recovered in ~20 min.
  A human approved the revert and a teammate executed it.
- Gotcha / rule: a *green* pipeline with a shrinking executed-test set is a
  coverage incident, not a quiet day. The sitrep now tracks executed-count.
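
One way this rule could be checked, as a minimal sketch: compare the
executed-test sets of a known-good run and the current run. The function
name and the test IDs are for illustration, not what the sitrep actually
runs; the 10% tolerance follows the worked-example paging policy in
`templates/ONCALL.md`:

```python
def coverage_incident(baseline, current, pipeline_green, tolerance=0.10):
    """Hypothetical check: return the tests a green run stopped executing.

    The 10% default tolerance matches the example paging threshold:
    executed-test count drops >10% vs the last good build.
    """
    baseline, current = set(baseline), set(current)
    floor = len(baseline) * (1 - tolerance)
    # Only a green run can pass for a quiet day, so only green runs are flagged.
    if pipeline_green and len(current) < floor:
        return sorted(baseline - current)  # the executed-set diff
    return []


# Hypothetical test IDs from a known-good run and from the current run.
good = ["test_a", "test_b", "test_c", "test_d"]
now = ["test_a", "test_c"]
print(coverage_incident(good, now, pipeline_green=True))  # ['test_b', 'test_d']
```

The count triggers the alarm and the set difference supplies the evidence,
so a one-for-one rename alone does not fire the check.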

## 2026-06-22 · Example investigation: deploy-status webhook went dark · #deploy-rollout · thread-link
| step | result |
|---|---|
| webhook config present in template | ✅ (link) |
| receiver endpoint healthy | ✅ (link) |
| receiver auth permits the sender | ✅ on paper (link) |
| a real delivery observed end-to-end | ❌ none in 6 days |
- Checked out on paper: config, endpoint, and permissions (everything that
  SHOULD make it work), each verified ✅.
- Could not verify: which identity actually arrives at the receiver. The
  owner should run: {{one-line log query on the receiver, drafted}}.
- Rabbit holes eliminated: "receiver was down" → uptime graph flat-green
  all week (link); "config reverted" → template history shows no change
  (link).
- Confidence: ~70% that the sender's identity is rewritten in transit; the
  remaining ~30% is a silent drop between the proxy hops, as named in the
  escalation. (Resolved the next day; see the worked investigation in
  `skills/triage/references/deploy-rollout.md`, which this entry
  graduated into.)

## 2026-06-14 · Example: theorized from config instead of checking metrics · #process · thread-link
- What happened: an hour went into a plausible config theory that the
  metrics didn't support.
- Root cause: the config was reviewed before the data.
- Fix: n/a (process lesson).
- Gotcha / rule: query the data first, then theorize. Config tells you what
  *could* go wrong; metrics tell you what *did*. (Promoted to CLAUDE.md
  rule 5.)

- GOTCHA (2026-06-08, example): the team's code-search tool silently
  treats files containing multibyte UTF-8 as binary and returns no
  matches for them; an hour was lost chasing phantom "reverted" code. When
  evidence says something impossible, suspect the measuring instrument first.
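
A second, independent instrument can settle that kind of doubt. A minimal
sketch of a byte-level search that makes no text-versus-binary guess,
assuming UTF-8 sources small enough to read whole; `files_containing`, the
file names, and `SKIP_RULES` are hypothetical:

```python
import tempfile
from pathlib import Path


def files_containing(root, needle):
    """Hypothetical cross-check: list files whose raw bytes contain needle."""
    pattern = needle.encode("utf-8")  # assumption: sources are UTF-8
    return sorted(
        path
        for path in Path(root).rglob("*")
        # Comparing bytes skips decoding, so no file is dropped as "binary".
        if path.is_file() and pattern in path.read_bytes()
    )


# Hypothetical tree: the matching file also holds multibyte characters.
with tempfile.TemporaryDirectory() as tmp:
    Path(tmp, "rules.py").write_text("# café ✅\nSKIP_RULES = []\n", encoding="utf-8")
    Path(tmp, "other.py").write_text("pass\n", encoding="utf-8")
    hits = [path.name for path in files_containing(tmp, "SKIP_RULES")]

print(hits)  # ['rules.py']
```

A hit here with no hit in the search tool points at the tool, not the code.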
