<!-- Copyright 2026 Anthropic PBC -->
<!-- SPDX-License-Identifier: Apache-2.0 -->

# paging-log.md — {{YYYY-MM}}

<!-- Claude adds an entry on EVERY page/no-page decision (CLAUDE.md rule 3a).
     Rotate monthly: move this file to paging-log/{{YYYY-MM}}.md and start
     a fresh one. This file is the tuning data for alert-gardening
     (post-incident rule proposals) and the source of the handoff's
     on-call-health and intake-health numbers. -->
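
A minimal sketch of the monthly rotation, assuming the `paging-log/` archive directory sits next to the live log and the fresh log is generated from this template. The function `rotate_log` and its parameters are hypothetical names, not existing tooling.

```python
from pathlib import Path


# Hypothetical helper: name, parameters, and directory layout are assumptions.
def rotate_log(log: Path, template: Path, closing_month: str, new_month: str) -> Path:
    """Archive the live log and start a fresh one; return the archive path."""
    # Assumption: paging-log/ lives in the same directory as the live log.
    archive_dir = log.parent / "paging-log"
    archive_dir.mkdir(exist_ok=True)
    archive = archive_dir / f"{closing_month}.md"

    # Refuse to clobber a month that has already been rotated.
    if archive.exists():
        raise FileExistsError(f"{archive} already exists")

    # Fill only the first placeholder (the title); later ones are instructions.
    fresh = template.read_text(encoding="utf-8").replace("{{YYYY-MM}}", new_month, 1)

    log.rename(archive)
    log.write_text(fresh, encoding="utf-8")
    return archive
```

Reading the template before the rename means a missing template fails early and leaves the live log in place.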

Entry format:

```
## {{ts}} · {{signal}} · DECISION: {{page @handle / no-page → morning log}}
- Values: {{error rate 3.4%, sustained 7 min (threshold >2% / 5 min)}}
- Clause: {{which paging-table row tripped, or which exemption applied
  ("deploy window 10:00–10:20 — exempt")}}
- Ambiguity: {{none / "borderline — resolved toward paging per the
  tier-ambiguity rule, because …"}}
- Ladder: {{paged 02:14 → acked 02:19 by a human / no ack by {{02:29}} →
  escalated once to @{{group}} → terminal step taken: {{…}}. Partial
  states get their own lines: ack-then-silence nudge, re-fire-after-ack
  (new decision, new entry), page-unconfirmed → fallback path.}}
- Links: {{alert, thread, incident record}}
```
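
A minimal sketch of how entries in this format could be written newest first and tallied by decision, assuming the comment at the bottom of this file is the insertion marker and stays on a single line. `add_entry`, `count_decisions`, and both regular expressions are hypothetical, and the tally is only a raw page/no-page count, not the handoff's definition of its health numbers.

```python
import re
from collections import Counter

# Assumption: the marker is a one-line HTML comment ending in "newest first".
MARKER = re.compile(r"^<!-- .*newest first -->$", re.MULTILINE)
# Assumption: DECISION always starts with the literal "page" or "no-page".
HEADER = re.compile(r"^## .+ · .+ · DECISION: (page|no-page)\b", re.MULTILINE)


def _split_at_marker(log: str) -> tuple[str, str]:
    """Split the log into (text up to and including the marker, entries)."""
    match = MARKER.search(log)
    if match is None:
        raise ValueError("insertion marker not found")
    return log[: match.end()], log[match.end():].lstrip("\n")


# Hypothetical helper.
def add_entry(log: str, entry: str) -> str:
    """Place the entry directly under the marker, above older entries."""
    head, older = _split_at_marker(log)
    result = f"{head}\n\n{entry.strip()}\n"
    return f"{result}\n{older}" if older else result


# Hypothetical helper.
def count_decisions(log: str) -> Counter:
    """Count page vs no-page headers, looking only below the marker."""
    _, entries = _split_at_marker(log)
    return Counter(HEADER.findall(entries))
```

Counting only below the marker keeps anything in the preamble from being mistaken for a logged decision.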

---

<!-- insert each new entry directly below this line, newest first -->
