<!-- Copyright 2026 Anthropic PBC -->
<!-- SPDX-License-Identifier: Apache-2.0 -->

# routines.md — the paste-ready standing work

<!-- Filled in by oncall-setup Phase 4 with your channel names, cadences,
     and STACK.md bindings. A HUMAN pastes each into the channel — the kit
     never installs standing work the channel didn't see. Order matters:
     read-only routines first; paging last, after the shadow period. -->

Routines are thin on purpose: they decide *when and where*; the skills and
ONCALL.md decide *how*. If you're tempted to put a threshold or a format
into a routine, stop: that's policy, so PR it into the repo instead.

Include a timezone in every schedule ("9am {{TZ}}"), or it defaults to UTC.
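
A minimal sketch (for reading, not for pasting) of what the UTC default does
to a "9am" schedule. The helper `local_fire_time`, the sample date, and the
fixed UTC-8 team offset are hypothetical; a real scheduler would presumably
use a named zone so daylight saving is handled.

```python
from datetime import datetime, timedelta, timezone

def local_fire_time(hour, schedule_tz, team_tz):
    """Hypothetical helper: team wall-clock time at which a schedule fires."""
    # A schedule with no timezone is read as UTC.
    tz = timezone.utc if schedule_tz is None else schedule_tz
    fire = datetime(2026, 1, 5, hour, tzinfo=tz)  # arbitrary sample date
    return fire.astimezone(team_tz).strftime("%H:%M")

team = timezone(timedelta(hours=-8))  # assumption: team sits at UTC-8
print(local_fire_time(9, team, team))  # 09:00
print(local_fire_time(9, None, team))  # 01:00
```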

## What this costs (read once)

Standing work is where agent token spend lives; this kit is built to keep
it low. The handoff is weekly. The alert-watch routine is event-driven —
it costs nothing when nothing fires, and storms are batched into one
triage. There are **no fast-polling items**. Verification after
a fix is three bounded checks, not a polling loop. The one thing YOU
control that dominates cost: which channels the watch routine covers
(don't watch high-volume channels whose alerts are rarely actionable —
fix those alerts first).

There is deliberately no *polling* status service. The optional weather
routine (routine 6) is a deterministic cadence guard in front of an
event-gated compose step: the schedule fires often, but most firings are a
two-read early exit that posts nothing and costs a few hundred tokens. The
channel only hears about *events*; the report page absorbs everything else.
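
One way to picture the guard-then-gate shape, as a sketch rather than the
weather skill's actual logic. The two reads are the last stored report and
the open incident records, and a firing exits early when less than the
target gap minus 2 minutes has passed; the channel gets a post only when
one of the skill's gates fires. All names are hypothetical; the 10/60
minute gaps are routine 6's placeholder values.

```python
from dataclasses import dataclass

@dataclass
class WeatherState:  # hypothetical persisted state
    last_full_min: float = float("-inf")

def weather_firing(now_min, state, page_open, collect, tight=10, quiet=60):
    # Cadence guard: deterministic, needs only the two cheap inputs.
    gap = tight if page_open else quiet
    if now_min - state.last_full_min < gap - 2:  # -2 absorbs scheduler jitter
        return "early-exit"
    # Full cycle: the report page is refreshed every time we get here.
    gates_fired = collect()
    # Gate: post only when one of the skill's gates fires.
    state.last_full_min = now_min
    return "report+post" if gates_fired else "report"

state = WeatherState()
results = [
    weather_firing(0, state, False, lambda: []),
    weather_firing(10, state, False, lambda: []),
    weather_firing(60, state, False, lambda: []),
    weather_firing(70, state, True, lambda: ["incident opened"]),
]
print(results)  # ['report', 'early-exit', 'report', 'report+post']
```

The expensive `collect` step never runs on an early exit, which is where
the savings come from.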

Rough token anchors so you can budget (model- and stack-dependent —
treat as order-of-magnitude, and **measure during your pilot**, which is
what the spend limit is for): a single triage ≈ 30–100k tokens
(page-severity with parallel fan-out can be several ×); the weekly
handoff ≈ 50–150k; a quiet week ≈ one handoff; weather ≈ 2–5k per full
cycle and ~0.3k per early-exit — a quiet day is a handful of full cycles.
Convert at your model's current pricing.
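
A back-of-envelope sketch that multiplies those anchors out. The function
name and the five-triage week are assumptions; it also assumes no
page-severity fan-out, and leaves out weather and the morning sitrep (the
sitrep has no anchor here).

```python
TRIAGE, HANDOFF = (30_000, 100_000), (50_000, 150_000)  # (low, high) tokens

def week(triages):
    """Hypothetical helper: (low, high) tokens for one week."""
    return tuple(h + triages * t for h, t in zip(HANDOFF, TRIAGE))

print(week(5))  # (200000, 650000), assumed five triages
```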

## How detection is wired (read before pasting)

Your existing deterministic alerting stays the source of truth: PagerDuty
(or equivalent) fires alerts into your alert channels, and page-worthy
alerts page humans directly, exactly as before. **Claude is never in the
detection path**: its standing role is to watch the alert channels and
triage what fires (routine 2). Its role in detection itself is
propose-and-tune only: starter rules for new services (section 3), plus
coverage gaps and tuning from the post-incident loop. Humans always install
the resulting rules into the real alerting tool, where they cannot die
silently.

## 1 · Weekly handoff (read-only)

```
@Claude every {{Monday at 8am {{TZ}}}}, run the handoff skill from the repo
for the past week and post the result here.
```

## 2 · Watch alert channels → triage (posts diagnoses)

<!-- During the shadow period, change "post ... in its thread" to
     "post ... in {{#review-channel}}" and grade daily per eval/replay.md. -->

```
@Claude watch {{#alerts-channel-1}} and {{#alerts-channel-2}}. When a new
alert lands, run the triage skill from the repo and post the diagnosis in
its thread — correlate across channels first, per the skill. If several
alerts land together or relate to an open incident, triage them as one
batch per the skill: one diagnosis naming every alert it accounts for,
never one post per alert. Propose fixes only — never execute anything.
```
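
A minimal sketch of the batching rule, not the triage skill's method. It
assumes "land together" means within `window_s` seconds of the previous
unmatched alert and "relate to an open incident" means the same service.
The window, field names, and sample alerts are hypothetical; a real window
is policy and belongs in the repo.

```python
def batch_alerts(alerts, open_incidents, window_s=300):
    """Hypothetical helper: map batch key -> alert ids, one diagnosis each."""
    batches, burst, last_ts = {}, 0, None
    for alert in sorted(alerts, key=lambda a: a["ts"]):
        key = open_incidents.get(alert["service"])  # assumed match: service
        if key is None:
            # A gap longer than the assumed window starts a new burst.
            if last_ts is not None and alert["ts"] - last_ts > window_s:
                burst += 1
            last_ts = alert["ts"]
            key = f"burst-{burst}"
        batches.setdefault(key, []).append(alert["id"])
    return batches

alerts = [  # made-up alerts; ts is in seconds
    {"id": "a1", "ts": 0, "service": "api"},
    {"id": "a2", "ts": 40, "service": "web"},
    {"id": "a3", "ts": 90, "service": "db"},
    {"id": "a4", "ts": 2000, "service": "api"},
]
print(batch_alerts(alerts, {"db": "INC-1"}))
# {'burst-0': ['a1', 'a2'], 'INC-1': ['a3'], 'burst-1': ['a4']}
```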

## 3 · New service? Starter alerts, not a bridge

There is no standing routine for new services — detection is always
deterministic. Before (or at) launch, ask in the channel:

```
@Claude {{service}} launches soon and has no alerts. Propose conservative
starter rules — borrow thresholds from our closest existing service's
mined values plus standard defaults — paste-ready for {{alerting tool}},
for a human to install before launch.
```

A human installs them. From the first real incident onward, the
post-incident loop tunes them, using triage's "would a rule have caught
this earlier?" question and the alert-coverage report.
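
One possible reading of "mined values plus standard defaults", sketched
under the assumption that a mined value wins over a default for the same
metric. Every metric name, number, and field here is a made-up placeholder,
not a recommended threshold.

```python
DEFAULTS = {"error_rate_pct": 5.0, "p99_latency_ms": 1000}  # placeholders

def propose_starter_rules(service, mined, defaults=DEFAULTS):
    """Hypothetical helper: returns proposals only and installs nothing."""
    merged = {**defaults, **mined}  # assumption: mined overrides default
    return [
        {"service": service, "metric": metric, "threshold": value,
         # Record provenance so the human installer can review each number.
         "source": "borrowed" if metric in mined else "default"}
        for metric, value in sorted(merged.items())
    ]

rules = propose_starter_rules("new-svc", {"p99_latency_ms": 400})
for rule in rules:
    print(rule["metric"], rule["threshold"], rule["source"])
# error_rate_pct 5.0 default
# p99_latency_ms 400 borrowed
```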

## 4 · Routine registry (Claude curates; paste once)

```
@Claude maintain the "Standing work in this channel" canvas (or pinned
note): whenever a routine here is created, edited, promoted from shadow,
or disabled, update the registry — each routine's name, schedule, one-line
purpose, live/shadow status, and last-changed date. End it with: "to
change when/where, edit the routine here; to change how/policy, PR
{{repo}}."
```
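
A sketch of what one registry rendering could look like, using the five
fields and the closing line from the prompt. The table layout, the
`render_registry` helper, the sample row, and the repo name are assumptions.

```python
FIELDS = ("name", "schedule", "purpose", "status", "last_changed")

def render_registry(routines, repo):
    """Hypothetical helper: Markdown table (assumed layout) plus footer."""
    lines = ["| " + " | ".join(FIELDS) + " |", "|" + "---|" * len(FIELDS)]
    for routine in routines:
        lines.append("| " + " | ".join(routine[f] for f in FIELDS) + " |")
    lines.append("")  # blank line ends the table before the footer
    lines.append("to change when/where, edit the routine here; "
                 f"to change how/policy, PR {repo}.")
    return "\n".join(lines)

sample = [{"name": "Weekly handoff", "schedule": "Mon 8am UTC",
           "purpose": "post last week's handoff", "status": "live",
           "last_changed": "2026-01-05"}]  # made-up row
print(render_registry(sample, "example/oncall"))  # hypothetical repo name
```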

## 5 · Morning sitrep (weekdays, read-only)

```
@Claude every weekday at {{8:30am {{TZ}}}}: read paging-log.md and the
lessons.md entries since the last sitrep, plus the open incident records,
and post at most 6 lines: each open incident (state + one-line story a
fresh reader can land on), yesterday's log-tier observations worth a
human eye, and any zombie (open, silent >{{24h}} — per ONCALL.md's
lifecycle rules, with the three-leg evidence line). If there is genuinely
nothing — no open incidents, no log-tier entries — post nothing at all.
```
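
The sitrep's shape (6-line cap, zombie flag, silence when empty) can be
sketched as below. The record fields, the `[ZOMBIE]` tag, and the sample
incident are hypothetical, and the three-leg evidence line is left out
because ONCALL.md defines it.

```python
from datetime import datetime, timedelta

def sitrep(incidents, log_notes, now, zombie_after=timedelta(hours=24), cap=6):
    """Hypothetical helper: the text to post, or None to post nothing."""
    open_incidents = [i for i in incidents if i["open"]]
    if not open_incidents and not log_notes:
        return None
    lines = []
    for inc in open_incidents:
        # Zombie: open and silent for longer than the threshold.
        silent = now - inc["last_activity"] > zombie_after
        tag = " [ZOMBIE]" if silent else ""
        lines.append(f"{inc['id']} {inc['state']}: {inc['story']}{tag}")
    lines += [f"log: {note}" for note in log_notes]
    # Assumption: incidents come first, so the cap trims log notes first.
    return "\n".join(lines[:cap])

now = datetime(2026, 1, 7, 8, 30)
stale = {"id": "INC-2", "open": True, "state": "active",  # made-up record
         "story": "queue lag", "last_activity": datetime(2026, 1, 5, 9, 0)}
print(sitrep([stale], [], now))  # INC-2 active: queue lag [ZOMBIE]
print(sitrep([], [], now))       # None
```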

## 6 · Weather report (opt-in — read the cost paragraph first)

```
@Claude every {{10 min}}, run the weather skill from the repo. Its Phase 0
is the cadence guard — target gap {{10 min}} when a page-severity incident
is open, {{60 min}} when quiet — so most firings exit in two reads. Post
to this channel only when one of the skill's gates fires; update the
{{report canvas / repo file}} every full cycle regardless.
```

The schedule interval is the *tightest* cadence you ever want; the guard
inside the skill decides whether a firing does anything. Never set the
schedule slower than the fastest target gap, or a page-severity incident
can't get its tight cadence.
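
A small sketch of why, assuming firings land exactly on schedule. The
guard runs a full cycle at the first firing at or past the target gap minus
2 minutes. The helper `effective_gap` and the 30 and 25 minute schedules
are hypothetical.

```python
import math

def effective_gap(schedule_min, target_min):
    """Hypothetical helper: minutes between full cycles."""
    # The guard can only act on a firing, so round up to a whole interval.
    return math.ceil((target_min - 2) / schedule_min) * schedule_min

print(effective_gap(10, 10))  # 10: page-severity cadence is met
print(effective_gap(10, 60))  # 60: quiet cadence is met
print(effective_gap(30, 10))  # 30: schedule too slow, tight cadence lost
print(effective_gap(25, 60))  # 75: target is not a multiple, so it drifts
```

With firings exactly on schedule, a schedule longer than 2 minutes that
divides both target gaps evenly hits each one exactly.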

## Managing these

In the channel you can ask "what routines are set up here?", describe an
edit, or say "disable the {{Friday rollup}}". Anyone in the channel can do
all three, by design. The registry canvas is the at-a-glance version of the
first answer; the weekly handoff's drift check verifies it still matches
what's actually installed. For current status, anyone can simply ask in the
channel ("@Claude what's the state of things, safe to merge?"); on-demand
answers need no standing routine.
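
A minimal sketch of what such a drift check might compare, not the handoff
skill's implementation. It assumes both sides reduce to a name-to-schedule
mapping; the `drift` helper and the sample entries are hypothetical.

```python
def drift(registry, installed):
    """Hypothetical helper: compare two {name: schedule} mappings."""
    shared = registry.keys() & installed.keys()
    return {
        # Running in the channel but absent from the canvas.
        "unregistered": sorted(installed.keys() - registry.keys()),
        # Listed on the canvas but no longer installed.
        "missing": sorted(registry.keys() - installed.keys()),
        # Present on both sides with different schedules.
        "changed": sorted(n for n in shared if registry[n] != installed[n]),
    }

registry = {"handoff": "Mon 8am", "sitrep": "weekdays 8:30am"}  # made up
installed = {"handoff": "Mon 9am", "weather": "10 min"}         # made up
print(drift(registry, installed))
# {'unregistered': ['weather'], 'missing': ['sitrep'], 'changed': ['handoff']}
```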
